---
name: config-guide
description: Reference guide for configuring @Claude, covering agents, agent scopes, identity profiles, presets, connections, rules, GitHub repositories, and custom instructions. Explains the inheritance model and configuration best practices.
when_to_use: A user asks how to set up @Claude, how agent scopes/agents/profiles work, how configuration inherits across workspace and channels, how to add a GitHub repo or connection, or what the best practice is for read vs write access.
allowed-tools: Read
---

# @Claude — Configuration Guide

@Claude is configured through a small set of layered objects in the claude.ai
admin settings: **agents**, **agent scopes**, **identity profiles**, and the
**presets, connections, repos, and instructions** attached to them. How these
objects are layered determines what a given session can see and do.
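
As a rough mental model, layering can be sketched as a per-field merge from the
broadest layer to the narrowest. This is a minimal sketch of the first-non-empty
fields (default GitHub repos, default environment, default model), where a
narrower layer (a channel) overrides a broader one (the workspace) and an unset
field is inherited. The `resolve` helper, the field names, and the values are
hypothetical, and other fields follow different per-field rules in
`agents-and-scopes.md`: custom instructions are concatenated, and skills,
plugins, and identity profiles combine as a union.

```python
from typing import Any, Mapping


def resolve(layers: list[Mapping[str, Any]]) -> dict[str, Any]:
    """Hypothetical helper: merge layers ordered broadest to narrowest."""
    effective: dict[str, Any] = {}
    for layer in layers:
        for field, value in layer.items():
            # An empty value means "unset", so any earlier value is kept.
            if value:
                # A later (narrower) layer replaces the value.
                effective[field] = value
    return effective


# Hypothetical field names and values, for illustration only.
workspace = {"default_repos": ["acme/docs"], "default_environment": "standard"}
channel = {"default_repos": ["acme/api"], "default_environment": None}

effective = resolve([workspace, channel])
print(effective)
# {'default_repos': ['acme/api'], 'default_environment': 'standard'}
```

In this sketch each field resolves independently: the channel changes the
repos but still inherits the workspace environment.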

This guide is currently written for the **Slack** surface.

This skill is an **index**. Read the reference file below that matches the
topic the user is asking about; each file is short and self-contained.

| Topic | Reference file |
|---|---|
| Agents, agent scopes, the resolution chain, and per-field inheritance | `agents-and-scopes.md` |
| Identity profiles, scopes, rules, credentials, repo permissions | `identity-profiles.md` |
| Presets, connections (OAuth / MCP), how to install one | `connections-and-presets.md` |
| GitHub repositories and custom instructions | `github-and-instructions.md` |
| Best practices: profile layout, read-only vs read/write, rollout | `best-practices.md` |

All reference files live alongside this `SKILL.md` in the same directory.

After explaining a configuration change, you can suggest that the user run the
`debug-plugins` skill in a **new** Slack thread to confirm the change took
effect inside the container.
