# Agents and agent scopes

## Concepts

- An **agent** is the unit of identity for `@Claude`. It owns sessions and
  carries configuration: the model, skills, plugins, default GitHub repos,
  default environment, and custom instructions.

- Every organization has exactly one **org-level agent**. This is what a bare
  `@Claude` mention resolves to when no narrower agent scope matches.

- An **agent scope** is an agent overlay bound to a specific Slack surface:
  - A **workspace agent scope** applies to every channel in one Slack workspace.
  - A **channel agent scope** applies to exactly one channel.
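
One way to picture these concepts is as a small data model. This is a minimal
sketch, not the real schema: the names `AgentConfig`, `AgentScope`, and
`applies_to`, and the IDs in the example, are all hypothetical. It shows that a
scope is an overlay carrying the same kind of configuration as an agent, plus
the Slack surface it is bound to.

```python
from dataclasses import dataclass, field
from typing import Optional


# Hypothetical types for illustration only; not a real Claude or Slack API.
@dataclass
class AgentConfig:
    """Configuration carried by the org-level agent or by a scope overlay."""

    model: Optional[str] = None
    skills: list[str] = field(default_factory=list)
    plugins: list[str] = field(default_factory=list)
    repos: list[str] = field(default_factory=list)
    environment: Optional[str] = None
    instructions: str = ""


@dataclass
class AgentScope:
    """An overlay bound to a whole workspace or to one channel in it."""

    workspace_id: str
    channel_id: Optional[str] = None  # Assumption: None marks a workspace scope.
    config: AgentConfig = field(default_factory=AgentConfig)

    def applies_to(self, workspace_id: str, channel_id: str) -> bool:
        if self.workspace_id != workspace_id:
            return False
        # A workspace scope matches every channel; a channel scope matches one.
        return self.channel_id is None or self.channel_id == channel_id


# Hypothetical IDs.
workspace_scope = AgentScope(workspace_id="W1")
channel_scope = AgentScope(workspace_id="W1", channel_id="C1")

print(workspace_scope.applies_to("W1", "C2"))  # True
print(channel_scope.applies_to("W1", "C2"))  # False
```

The org-level agent needs no binding in this sketch, because it applies
everywhere in the organization.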

## Resolution chain

When `@Claude` is mentioned, configuration is resolved along this chain:

```
channel agent scope  →  workspace agent scope  →  org-level agent
(if one exists)         (if one exists)           (always exists)
```

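The most specific scope is consulted first, and resolution falls back toward
the org-level agent for anything that scope leaves unset. Some fields are
merged across the chain rather than overridden; see
[Per-field inheritance](#per-field-inheritance).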
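
The lookup can be sketched as follows, assuming each scope is a plain
dictionary and channel scopes are keyed by `(workspace_id, channel_id)`. The
functions `resolution_chain` and `first_set`, and all IDs and values, are
hypothetical. The sketch shows how missing scopes drop out of the chain and how
an unset field falls back to the next scope.

```python
# Hypothetical helpers for illustration only; not a real API.
def resolution_chain(org_agent, workspace_scopes, channel_scopes,
                     workspace_id, channel_id):
    """Return the scopes that apply to a mention, most specific first."""
    candidates = [
        channel_scopes.get((workspace_id, channel_id)),  # may not exist
        workspace_scopes.get(workspace_id),  # may not exist
        org_agent,  # always exists
    ]
    return [scope for scope in candidates if scope is not None]


def first_set(chain, key):
    """Return the value from the most specific scope that sets `key`."""
    for scope in chain:
        if scope.get(key):
            return scope[key]
    return None


# Hypothetical configuration values.
org = {"name": "org", "model": "model-a", "environment": "env-default"}
workspaces = {"W1": {"name": "workspace", "model": "model-b"}}
channels = {("W1", "C1"): {"name": "channel"}}

chain = resolution_chain(org, workspaces, channels, "W1", "C1")
print([scope["name"] for scope in chain])  # ['channel', 'workspace', 'org']
print(first_set(chain, "model"))  # model-b
print(first_set(chain, "environment"))  # env-default
```

A mention in a workspace with no scopes produces a chain containing only the
org-level agent.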

## Per-field inheritance

Inheritance is **per-field**, not all-or-nothing. Different fields combine
along the chain in different ways:

| Field | Behavior along the chain |
|---|---|
| Custom instructions | **Concatenated**, org → workspace → channel. A channel agent scope's instructions are *appended after* its parents' instructions and never replace them. |
| Skills | **Union.** An agent scope can add skills but cannot remove a parent's. |
| Plugins | **Union.** Same as skills. |
| Default GitHub repos | **First-non-empty.** An agent scope that sets *any* repos replaces the parent's list entirely. Leave empty to inherit. |
| Default environment | **First-non-empty.** The most specific scope that sets an environment wins. |
| Default model | **First-non-empty.** The most specific scope that sets a model wins. |
| Identity profiles | **Additive union**, resolved separately. Every profile bound to any scope in the chain applies. |
| Memory | **Per agent scope, never inherited.** Each agent scope has its own isolated memory store. |
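
The table's rules can be sketched as a single merge function. This is a minimal
sketch. The `resolve` function, dictionary keys, and values are hypothetical,
and identity profiles are folded into the same function only for brevity.

```python
# Hypothetical merge logic for illustration only; not the real resolver.
def resolve(chain):
    """Merge a chain of scope dicts ordered most specific first."""
    top_down = list(reversed(chain))  # org -> workspace -> channel

    def union(key):
        # Every scope in the chain can add items; none can remove a parent's.
        return {item for scope in chain for item in scope.get(key, [])}

    def first_non_empty(key):
        # The most specific scope with a non-empty value wins outright.
        return next((scope[key] for scope in chain if scope.get(key)), None)

    # Instruction texts in concatenation order: org -> workspace -> channel.
    instructions = [
        scope["instructions"] for scope in top_down if scope.get("instructions")
    ]
    return {
        "instructions": instructions,
        "skills": union("skills"),
        "plugins": union("plugins"),
        "repos": first_non_empty("repos"),
        "environment": first_non_empty("environment"),
        "model": first_non_empty("model"),
        "profiles": union("profiles"),
        # Memory is per-agent scope and never inherited, so it is not merged.
    }


# Hypothetical configuration values.
org = {
    "instructions": "Be concise.",
    "skills": ["triage"],
    "repos": ["example-org/api"],
    "model": "model-a",
}
workspace = {"skills": ["triage", "review"], "environment": "env-staging"}
channel = {"instructions": "Focus on frontend bugs.", "repos": ["example-org/web"]}

config = resolve([channel, workspace, org])
print(sorted(config["skills"]))  # ['review', 'triage']
print(config["repos"])  # ['example-org/web']
print(config["model"])  # model-a
```

Concatenation walks the chain from the org-level agent down and union collects
from every scope, while first-non-empty walks it from the channel up and stops
at the first match.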

## Practical implications

- To give **one channel** a different repo set, set repos on that channel's
  agent scope. Because repos are first-non-empty, this fully replaces the
  parent's list, so list any parent repos the channel still needs.
- To add a skill or plugin **everywhere**, add it to the org-level agent (or to
  an identity profile bound at org scope). Children inherit it automatically.
- You cannot use a child agent scope to *remove* a skill, plugin, or
  instruction that a parent provides, because union and concatenation only add.
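
These implications can be checked against a small sketch, assuming each chain
is given as one list per scope, most specific first. The helpers
`effective_repos` and `effective_skills`, and the repo and skill names, are
hypothetical.

```python
# Hypothetical helpers for illustration only; not a real API.
def effective_repos(*repo_lists):
    """First-non-empty: return the first list that has any entries."""
    return next((repos for repos in repo_lists if repos), [])


def effective_skills(*skill_lists):
    """Union: return every skill set anywhere in the chain."""
    return set().union(*skill_lists)


# Hypothetical org-level values.
org_repos = ["example-org/api"]
org_skills = ["triage"]

# Setting any repo on the channel replaces the parent's list.
replaced = effective_repos(["example-org/web"], [], org_repos)
print(replaced)  # ['example-org/web']

# Keeping a parent repo requires listing it again on the channel.
relisted = effective_repos(["example-org/web", *org_repos], [], org_repos)
print(relisted)  # ['example-org/web', 'example-org/api']

# An empty repo list inherits; it does not clear the parent's repos.
inherited = effective_repos([], [], org_repos)
print(inherited)  # ['example-org/api']

# An org-level skill stays in effect even when the channel omits it.
skills = effective_skills(["review"], [], org_skills)
print(sorted(skills))  # ['review', 'triage']
```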
