# Best practices

- **Put plugins on identity profiles, not directly on agent scopes.** A profile
  bound at org scope makes the plugin available everywhere in one step.
  Attaching the same plugin to individual agent scopes means re-adding it for
  every new channel and keeping every copy in sync by hand.

- **Use separate profiles for read-only and read/write access.** Create one
  profile with read-only GitHub permissions and broad network rules, and bind
  it at org scope so every session can *read*. Create a second profile with
  write permissions and bind it **only** to the agent scopes (channels) where
  Claude should be allowed to push or merge. This limits the blast radius: a
  misconfigured or experimental channel can't accidentally write to production
  repos.

- **Prefer workspace agent scopes to per-channel ones for shared config.** If
  ten channels need the same setup, configure one workspace agent scope instead
  of ten channel scopes. Create channel agent scopes only for genuine
  per-channel differences, such as a different default repo or a
  channel-specific instruction.

- **Config changes apply to new sessions only.** After changing profiles,
  plugins, repos, or instructions, start a **fresh Slack thread** to pick them
  up. Existing threads keep the configuration they were started with for their
  entire lifetime.

- **Verify with the debug skill.** After any configuration change, ask Claude
  in a new thread to run the `debug-plugins` skill and confirm what actually
  loaded inside the container.
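
The practices above can be sketched as a toy model that shows how profile
placement might affect what a thread receives. This is a minimal sketch, not
the product's actual configuration format or resolution logic. All class,
function, scope, profile, and plugin names are hypothetical. It also assumes
that org, workspace, and channel bindings combine additively, with every
matching profile contributing its plugins and permissions.

```python
from dataclasses import dataclass


@dataclass(frozen=True)
class Profile:
    """Hypothetical stand-in for an identity profile."""
    name: str
    plugins: frozenset = frozenset()
    can_write: bool = False  # read-only GitHub access unless set to True


@dataclass(frozen=True)
class Session:
    """Immutable snapshot of the config a thread was started with."""
    plugins: frozenset
    can_write: bool


def start_session(bindings, workspace, channel):
    """Resolve bindings once, as if a fresh Slack thread were started."""
    # Assumption: profiles from all three scope levels are merged additively.
    scopes = ("org", f"workspace:{workspace}", f"channel:{channel}")
    profiles = [p for scope in scopes for p in bindings.get(scope, [])]
    return Session(
        plugins=frozenset().union(*(p.plugins for p in profiles)),
        can_write=any(p.can_write for p in profiles),
    )


def broad_write_bindings(bindings):
    """List write-capable profiles bound to anything wider than one channel."""
    return [
        (scope, p.name)
        for scope, profiles in bindings.items()
        for p in profiles
        if p.can_write and not scope.startswith("channel:")
    ]


# Hypothetical layout: read-only at org scope, shared setup at workspace
# scope, and write access on a single channel.
bindings = {
    "org": [Profile("reader", frozenset({"repo-search"}))],
    "workspace:eng": [Profile("eng-shared", frozenset({"lint"}))],
    "channel:releases": [Profile("writer", can_write=True)],
}

old_thread = start_session(bindings, "eng", "sandbox")
release_thread = start_session(bindings, "eng", "releases")

# A later config change is only seen by sessions started after it.
bindings["workspace:eng"].append(Profile("eng-docs", frozenset({"docs"})))
new_thread = start_session(bindings, "eng", "sandbox")

print(old_thread.can_write, release_thread.can_write)  # False True
print(sorted(old_thread.plugins))  # ['lint', 'repo-search']
print(sorted(new_thread.plugins))  # ['docs', 'lint', 'repo-search']
print(broad_write_bindings(bindings))  # []
```

In this model, `sandbox` needs no channel-level binding to get the shared
plugins, and it never gains write access. The model only predicts what should
load; `debug-plugins` reports what actually did.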
