# Connections and presets

## Presets

A **preset** is a one-click integration template in the admin UI. Selecting a
preset creates the credential, network rule, and (where applicable) MCP server
entries that a common integration needs, so you don't hand-author each piece.
Use a preset whenever one exists for the service you're integrating.
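
As a mental model, a preset behaves like a template that expands into several
configuration entries at once. The sketch below is illustrative only: `Preset`,
`expand_preset`, the field names, the entry formats, and the example hosts are
all hypothetical. Rules are ordered allow/deny entries for outbound network
access, matched on host, path, and port; the sketch shows only the host.

```python
from dataclasses import dataclass
from typing import Optional


# Hypothetical model for illustration; not the product's real schema.
@dataclass(frozen=True)
class Preset:
    name: str
    host: str                         # rules match on host, path, and port
    mcp_server: Optional[str] = None  # only some integrations have one


def expand_preset(preset: Preset) -> dict:
    """Return the entries that selecting this preset would create."""
    entries = {
        "credential": f"{preset.name}-credential",
        "network_rule": f"allow {preset.host}",
    }
    # The MCP server entry is created only where applicable.
    if preset.mcp_server is not None:
        entries["mcp_server"] = preset.mcp_server
    return entries


with_mcp = expand_preset(Preset("tracker", "tracker.example.com", "tracker-mcp"))
without_mcp = expand_preset(Preset("wiki", "wiki.example.com"))

print(sorted(with_mcp))     # ['credential', 'mcp_server', 'network_rule']
print(sorted(without_mcp))  # ['credential', 'network_rule']
```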

## Connections

A **connection** is an authenticated link to an external service.

- **OAuth-based connections** (for example, Google Workspace) walk the admin
  through the provider's consent flow and store the resulting token as a
  credential on the chosen identity profile.
- **MCP connections** attach an MCP server to sessions. Once the server is
  attached, its tools become available in any session where the chosen identity
  profile applies.
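
The two connection types differ in what they add to the identity profile: one
stores a credential, the other contributes tools. A minimal sketch of that
difference, assuming a simplified in-memory profile; `IdentityProfile`, the
helper functions, and the token, server, and tool names are hypothetical and
are not a real API.

```python
from dataclasses import dataclass, field


# Hypothetical model for illustration; not a real API.
@dataclass
class IdentityProfile:
    credentials: dict = field(default_factory=dict)  # service -> token
    mcp_servers: dict = field(default_factory=dict)  # server -> tool names


def add_oauth_connection(profile: IdentityProfile, service: str, token: str) -> None:
    """Store the token obtained from the provider's consent flow."""
    profile.credentials[service] = token


def add_mcp_connection(profile: IdentityProfile, server: str, tools: list) -> None:
    """Attach an MCP server, recording the tools it exposes."""
    profile.mcp_servers[server] = list(tools)


def available_tools(profile: IdentityProfile) -> list:
    """List the MCP tools a session using this profile would see."""
    return sorted(tool for tools in profile.mcp_servers.values() for tool in tools)


profile = IdentityProfile()
add_oauth_connection(profile, "google-workspace", "placeholder-token")
add_mcp_connection(profile, "example-mcp", ["search", "create_item"])

print(list(profile.credentials))  # ['google-workspace']
print(available_tools(profile))   # ['create_item', 'search']
```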

## Installing a connection or preset

1. Open claude.ai → admin settings → **Claude in Slack**.
2. Select the identity profile that should carry the integration.
3. Open **Connections** (or **Presets**) and add the one you need.
4. Complete any provider consent flow if prompted.

The connection takes effect in the **next new session**. Existing Slack threads
keep the configuration they started with, so start a fresh thread to use the
new connection.
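
One way to picture this behavior is that each session takes a snapshot of the
profile's configuration when it starts. The sketch below assumes that snapshot
model for illustration; `Profile`, `Session`, `start_session`, and
`example-service` are hypothetical names, not the product's implementation.

```python
from dataclasses import dataclass, field


# Hypothetical snapshot model for illustration; not the real implementation.
@dataclass
class Profile:
    connections: set = field(default_factory=set)


@dataclass(frozen=True)
class Session:
    connections: frozenset  # fixed when the session starts


def start_session(profile: Profile) -> Session:
    """Copy the profile's current connections into a new session."""
    return Session(frozenset(profile.connections))


profile = Profile()
old_thread = start_session(profile)         # started before the install
profile.connections.add("example-service")  # admin adds the connection
new_thread = start_session(profile)         # started after the install

print("example-service" in old_thread.connections)  # False
print("example-service" in new_thread.connections)  # True
```

When a newly added connection seems to be missing, check first whether the
thread was started before the connection was installed.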
