# GitHub repositories and custom instructions

## GitHub repositories

Two separate settings affect which repositories a session works with. They are
easy to confuse:

1. **Repository permissions on an identity profile** grant the session the
   *ability* to read (and optionally write) specific repos. These permissions
   are **additive across every bound profile** (union): a repo permitted by any
   one bound profile is available to the session.

2. **Default source repos on an agent scope** determine which repos are
   *auto-cloned* into new sessions. This setting is **first-non-empty along the
   chain** of agent scopes, starting from the most specific one: an agent scope
   that sets any value replaces its parent's list entirely (the lists are not
   merged). Leave it empty to inherit the parent's list.
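
A minimal sketch of how the two rules differ, assuming each setting can be
modeled as a plain list of repo names and ignoring the read/write distinction.
The function names and the `acme/...` repos are placeholders for illustration,
not the product's actual implementation.

```python
def permitted_repos(bound_profiles: list[list[str]]) -> set[str]:
    """Hypothetical helper: union of repo permissions across bound profiles."""
    allowed: set[str] = set()
    for repos in bound_profiles:
        allowed.update(repos)  # additive: every profile contributes
    return allowed


def default_sources(scope_chain: list[list[str]]) -> list[str]:
    """Hypothetical helper: first non-empty list, most specific scope first."""
    for repos in scope_chain:
        if repos:  # a non-empty list wins outright; parents are not merged in
            return list(repos)
    return []  # no scope in the chain set a value


# Hypothetical repo names. Two profiles are bound to the session.
profiles = [["acme/api"], ["acme/api", "acme/docs"]]

# Chain order: channel (empty, inherits), workspace, org.
chain = [[], ["acme/docs"], ["acme/api"]]

print(sorted(permitted_repos(profiles)))  # prints ['acme/api', 'acme/docs']
print(default_sources(chain))             # prints ['acme/docs']
```

In this example `acme/api` is permitted but not auto-cloned, because the
workspace list replaces the org list rather than extending it.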

A repo must be permitted by (1) before it can appear in (2). Listing a repo as
a default source does not by itself grant access to it.
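
One way to picture this dependency is as a subset check: every default source
should already be in the permitted set. The sketch below assumes repo names
compare as exact strings; the helper name and repos are hypothetical.

```python
def unpermitted_defaults(defaults: list[str], permitted: set[str]) -> list[str]:
    """Hypothetical check: default sources that no bound profile permits."""
    # Assumes exact string matching on repo names.
    return [repo for repo in defaults if repo not in permitted]


# Hypothetical repo names.
permitted = {"acme/api", "acme/docs"}
defaults = ["acme/docs", "acme/infra"]

print(unpermitted_defaults(defaults, permitted))  # prints ['acme/infra']
```

Any repo this check returns needs a repository permission on an identity
profile first.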

**To add a repo:** install the Claude GitHub App on the repository, then add
the repo to an identity profile's repository permissions in admin settings.
After that, you can optionally add it to an agent scope's default sources.

## Custom instructions

Custom instructions are free text appended to Claude's system prompt for
sessions under a given agent, agent scope, or profile.

They can be set on:

- the org-level agent
- a workspace agent scope
- a channel agent scope
- an identity profile (as an instructions addendum)

**Concatenation order at runtime:**

```
org-level agent  →  workspace agent scope  →  channel agent scope  →  each bound profile's addendum
```
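
A minimal sketch of that order. The function name and the instruction text are
placeholders; the level order comes from this guide.

```python
def combined_instructions(
    org: str, workspace: str, channel: str, profile_addenda: list[str]
) -> list[str]:
    """Hypothetical helper: list instruction text in concatenation order."""
    # Level order: org, workspace, channel, then each profile's addendum.
    return [org, workspace, channel, *profile_addenda]


# Hypothetical instruction text.
parts = combined_instructions(
    org="Use British spelling.",
    workspace="Keep replies short.",
    channel="This channel handles billing questions.",
    profile_addenda=["Open pull requests as drafts."],
)
print(parts)
```

Every level that has text contributes to the result; a narrower level is
appended after a broader one and does not replace it.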

Put each instruction at the level where it belongs: org-level for universal
conventions, channel-level for channel-specific context. **Don't duplicate:**
a channel automatically inherits the org's text, so repeating that text at the
channel level only makes the prompt longer.
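
A rough way to spot duplication, assuming you can paste each level's text into
a script: list the channel lines that already appear in inherited text. The
helper is hypothetical and only catches exact repeats (ignoring case and
surrounding whitespace), not paraphrases.

```python
def repeated_lines(inherited: str, channel: str) -> list[str]:
    """Hypothetical helper: channel lines already present in inherited text."""
    # Normalize case and surrounding whitespace; ignore blank lines.
    seen = {line.strip().lower() for line in inherited.splitlines() if line.strip()}
    return [
        line.strip()
        for line in channel.splitlines()
        if line.strip().lower() in seen
    ]


# Hypothetical instruction text.
org_text = "Use British spelling.\nKeep replies short."
channel_text = "Keep replies short.\nThis channel handles billing questions."

print(repeated_lines(org_text, channel_text))  # prints ['Keep replies short.']
```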
