# Identity profiles

## What a profile is

An **identity profile** is a named, reusable bundle of policy:

- **Network rules**: ordered allow/deny entries for outbound traffic.
- **Credentials**: secrets (API keys, OAuth tokens) made available to the
  session's tools.
- **GitHub repository permissions**: read, and optionally write, access to
  specific repositories.
- **Plugins**: plugins attached to the profile load in every session it
  applies to.
- **Instructions addendum**: optional free text appended to the system prompt.

Profiles exist so that one policy bundle can be defined once and reused across
many scopes.
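
As a mental model, the five parts of a profile can be sketched as a single
record. This is an illustration only: the class names, field names, types, and
sample values are all assumptions, not the product's actual schema.

```python
from dataclasses import dataclass, field
from typing import Optional


# Hypothetical shape of one allow/deny entry; field names are assumed.
@dataclass(frozen=True)
class NetworkRule:
    action: str                 # "allow" or "deny"
    host: str
    path: str
    port: int


# Hypothetical shape of a profile; not the real schema.
@dataclass
class IdentityProfile:
    name: str
    # A list, because rule order matters.
    network_rules: list[NetworkRule] = field(default_factory=list)
    # repr=False keeps secrets out of the printed form of the object.
    credentials: dict[str, str] = field(default_factory=dict, repr=False)
    # Repository name mapped to "read" or "write".
    github_repos: dict[str, str] = field(default_factory=dict)
    plugins: list[str] = field(default_factory=list)
    instructions_addendum: Optional[str] = None


# Made-up sample profile.
engineering = IdentityProfile(
    name="engineering",
    network_rules=[NetworkRule("allow", "api.example.com", path="/v1", port=443)],
    credentials={"EXAMPLE_API_KEY": "placeholder-secret"},
    github_repos={"example-org/app": "read"},
    plugins=["example-plugin"],
)
```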

## Scopes and binding

Profiles are **bound to scopes**: the organization, a workspace agent scope,
or a channel agent scope.

- One profile can be bound to many scopes.
- One scope can have many profiles bound to it.

At session start, **every profile bound to any scope in the resolution chain is
applied, additively.** Profiles only *add* capabilities: binding a profile to a
channel agent scope cannot remove something an org-level profile already granted.
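
A minimal sketch of that additive resolution, using plugins as the example
capability. The chain runs channel, then workspace, then organization, and the
profiles bound along it form an additive union. The function names, scope
labels, and profile names are hypothetical.

```python
def applied_profiles(chain: list[str], bindings: dict[str, list[str]]) -> list[str]:
    """Collect every profile bound to any scope in the chain (hypothetical helper)."""
    result: list[str] = []
    for scope in chain:
        for profile in bindings.get(scope, []):
            # Union: a profile bound at two levels is listed only once.
            if profile not in result:
                result.append(profile)
    return result


def effective_plugins(profiles: list[str], plugins: dict[str, set[str]]) -> set[str]:
    """Union only: no profile can take away what another one granted."""
    granted: set[str] = set()
    for profile in profiles:
        granted |= plugins.get(profile, set())
    return granted


# Made-up bindings: "base" is bound to two scopes, and the workspace has two profiles.
bindings = {
    "org": ["base"],
    "workspace:acme": ["base", "eng"],
    "channel:oncall": ["pager"],
    "channel:random": ["fun"],
}
plugins = {"base": {"search"}, "eng": {"ci"}, "pager": set(), "fun": {"polls"}}

# Chain order: channel, workspace, organization.
chain = ["channel:oncall", "workspace:acme", "org"]
profiles = applied_profiles(chain, bindings)
print(profiles)                                      # ['pager', 'base', 'eng']
print(sorted(effective_plugins(profiles, plugins)))  # ['ci', 'search']
```

The channel's `pager` profile lists no plugins, yet the session keeps `search`
and `ci` from the broader scopes. The `fun` profile is bound to a channel
outside the chain, so it never applies.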

## Rules

Rules are ordered allow/deny entries for outbound network access, matched on
host, path, and port. When several profiles apply to the same session, their
rules are **merged into a single ordered list**; the first matching rule wins
for each request.

## Credentials

Credentials are secrets the profile injects for the session's tools, such as
an API key for an MCP server or an OAuth token created by a connection. They
are scoped to the session and are not visible in chat.

## GitHub repository permissions

A profile can grant the session read (and optionally write) access to specific
GitHub repositories. The **effective set is the union** across every profile
that applies to the session. See `github-and-instructions.md` for how this
interacts with the agent scope's *default source repos*.
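
A minimal sketch of the union, assuming each profile maps a repository to a set
of permissions. The function name and repository names are hypothetical, and
default source repos are left out.

```python
def effective_repo_access(grants: list[dict[str, set[str]]]) -> dict[str, set[str]]:
    """Union the per-repository permissions of all applied profiles (hypothetical helper)."""
    access: dict[str, set[str]] = {}
    for grant in grants:
        for repo, permissions in grant.items():
            # Permissions accumulate; nothing is ever removed.
            access.setdefault(repo, set()).update(permissions)
    return access


# Made-up grants from two profiles that apply to the same session.
org_profile = {"example-org/app": {"read", "write"}}
channel_profile = {"example-org/app": {"read"}, "example-org/docs": {"read"}}

access = effective_repo_access([org_profile, channel_profile])
print(sorted(access["example-org/app"]))   # ['read', 'write']
print(sorted(access["example-org/docs"]))  # ['read']
```

The read-only grant on `example-org/app` does not downgrade the write access
from the other profile, and the order of the profiles does not change the
result.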

## Where to manage

claude.ai → admin settings → **Claude in Slack** → **Profiles**.
